---
name: analyzing-financial-statements
description: This skill calculates key financial ratios and metrics from financial statement data for investment analysis
---

# Financial Ratio Calculator Skill

This skill calculates and interprets financial ratios to evaluate a company's profitability, liquidity, leverage, efficiency, and valuation.

## Capabilities

Calculate and interpret:
- **Profitability Ratios**: Return on Equity (ROE), Return on Assets (ROA), Gross Margin, Operating Margin, Net Margin
- **Liquidity Ratios**: Current Ratio, Quick Ratio, Cash Ratio
- **Leverage Ratios**: Debt-to-Equity, Interest Coverage, Debt Service Coverage
- **Efficiency Ratios**: Asset Turnover, Inventory Turnover, Receivables Turnover
- **Valuation Ratios**: Price-to-Earnings (P/E), Price-to-Book (P/B), Price-to-Sales (P/S), Enterprise Value to EBITDA (EV/EBITDA), Price/Earnings-to-Growth (PEG)
- **Per-Share Metrics**: Earnings per Share (EPS), Book Value per Share, Dividends per Share
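
A minimal sketch of one ratio from each category, using common textbook definitions. The function names, field names, and figures are hypothetical and may differ from what `calculate_ratios.py` uses. It assumes period-end balances, a simplified enterprise value (market cap plus debt minus cash), and no preferred dividends.

```python
def safe_div(numerator, denominator):
    """Return numerator / denominator, or None when the denominator is zero."""
    return numerator / denominator if denominator else None


def sample_ratios(f):
    """Hypothetical helper: compute one ratio per category from a flat dict."""
    market_cap = f["share_price"] * f["shares_outstanding"]
    # Assumption: simplified EV that ignores preferred stock and minority interest
    enterprise_value = market_cap + f["total_debt"] - f["cash"]
    return {
        "roe": safe_div(f["net_income"], f["equity"]),
        "current_ratio": safe_div(f["current_assets"], f["current_liabilities"]),
        "debt_to_equity": safe_div(f["total_debt"], f["equity"]),
        "asset_turnover": safe_div(f["revenue"], f["total_assets"]),
        "ev_to_ebitda": safe_div(enterprise_value, f["ebitda"]),
        # Assumption: no preferred dividends to subtract from net income
        "eps": safe_div(f["net_income"], f["shares_outstanding"]),
    }


# Illustrative figures only; field names are assumptions
company = {
    "revenue": 1000, "ebitda": 250, "net_income": 120,
    "total_assets": 2000, "equity": 800, "total_debt": 400, "cash": 50,
    "current_assets": 500, "current_liabilities": 250,
    "shares_outstanding": 100, "share_price": 24,
}
ratios = sample_ratios(company)
print(ratios["roe"], ratios["ev_to_ebitda"])  # 0.15 11.0
```

Many analysts use average rather than period-end balances for ROE and turnover ratios, so state which convention a result follows.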

## How to Use

1. **Input Data**: Provide financial statement data (income statement, balance sheet, cash flow statement), plus the share price for valuation ratios
2. **Select Ratios**: Specify which ratios to calculate, or use "all" to calculate every supported ratio
3. **Review Interpretation**: The skill calculates the ratios and interprets them against general industry benchmarks
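
The three steps above can be sketched as a small lookup table of ratios plus an interpretation rule. The names `RATIOS`, `calculate`, and `interpret_current_ratio` are hypothetical, not the interface of the bundled scripts, and the sketch assumes complete data with nonzero denominators.

```python
# Hypothetical registry mapping ratio names to formulas
RATIOS = {
    "net_margin": lambda d: d["net_income"] / d["revenue"],
    "current_ratio": lambda d: d["current_assets"] / d["current_liabilities"],
    "debt_to_equity": lambda d: d["total_debt"] / d["equity"],
}


def calculate(data, selection="all"):
    """Compute every registered ratio for "all", otherwise only the listed names."""
    names = list(RATIOS) if selection == "all" else list(selection)
    unknown = [name for name in names if name not in RATIOS]
    if unknown:
        raise ValueError(f"unsupported ratios: {unknown}")
    return {name: RATIOS[name](data) for name in names}


def interpret_current_ratio(value):
    """A value below 1 means current liabilities exceed current assets."""
    if value < 1:
        return "current liabilities exceed current assets"
    return "current assets cover current liabilities"


# Step 1: input data (illustrative figures)
data = {"revenue": 1000, "net_income": 100, "current_assets": 300,
        "current_liabilities": 200, "total_debt": 400, "equity": 800}
# Step 2: select ratios
selected = calculate(data, ["current_ratio"])
# Step 3: interpret
print(selected, interpret_current_ratio(selected["current_ratio"]))
```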

## Input Format

Financial data can be provided as:
- CSV files with financial line items
- JSON files with structured financial statements
- Text descriptions of key financial figures
- Excel files with financial statements
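
As a sketch of how different formats can feed the same calculations, the example below reduces a CSV and a JSON input to one flat dictionary. The column names (`line_item`, `value`), the JSON layout, and the helper names are assumptions for illustration, not a required schema.

```python
import csv
import io
import json


def from_csv(text):
    """Hypothetical loader: assumes one row per line item with columns line_item,value."""
    rows = csv.DictReader(io.StringIO(text))
    return {row["line_item"]: float(row["value"]) for row in rows}


def from_json(text):
    """Hypothetical loader: assumes line items grouped by statement, with unique names."""
    flat = {}
    for statement in json.loads(text).values():
        flat.update({item: float(value) for item, value in statement.items()})
    return flat


# The same illustrative figures in both formats
csv_text = "line_item,value\nrevenue,1000\nnet_income,120\nequity,800\n"
json_text = """{
    "income_statement": {"revenue": 1000, "net_income": 120},
    "balance_sheet": {"equity": 800}
}"""

print(from_csv(csv_text) == from_json(json_text))  # True
```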

## Output Format

Results include:
- Calculated ratio values
- Industry benchmark comparisons (when benchmarks are available)
- Trend analysis (when multiple periods are provided)
- Interpretation of what each ratio indicates
- An Excel report with formatted results
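
A minimal sketch of how one result entry might include the benchmark and trend fields only when their inputs exist. The `summarize` helper, its output keys, the period labels, and the benchmark value are hypothetical; periods are assumed to be in chronological order.

```python
def summarize(name, values_by_period, benchmark=None):
    """Hypothetical helper: build one result entry for a single ratio."""
    values = list(values_by_period.values())  # assumption: oldest period first
    result = {"ratio": name, "value": values[-1]}
    if benchmark is not None:
        # Positive means the latest value is above the benchmark
        result["vs_benchmark"] = values[-1] - benchmark
    if len(values) > 1:
        # Change from the previous period to the latest one
        result["change"] = values[-1] - values[-2]
    return result


# Illustrative values; 2.0 is a placeholder, not a real industry benchmark
entry = summarize("current_ratio", {"FY1": 1.5, "FY2": 1.75}, benchmark=2.0)
print(entry)
# {'ratio': 'current_ratio', 'value': 1.75, 'vs_benchmark': -0.25, 'change': 0.25}
```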

## Example Usage

"Calculate key financial ratios for this company based on the attached financial statements"

"What's the P/E ratio if the stock price is $50 and annual earnings are $2.50 per share?"

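The P/E question above reduces to price divided by earnings per share. A minimal sketch with a hypothetical `pe_ratio` helper, assuming the common convention of treating P/E as not meaningful when earnings are zero or negative:

```python
def pe_ratio(price, eps):
    """Hypothetical helper: P/E = share price / annual earnings per share."""
    # Assumption: report None instead of a negative or undefined P/E
    return price / eps if eps > 0 else None


print(pe_ratio(50, 2.50))  # 20.0
```
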
"Analyze the liquidity position using the balance sheet data"

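A liquidity request like the one above could compare the current, quick, and cash ratios, which count progressively fewer assets against the same current liabilities. This is a sketch with hypothetical field names and figures; it assumes the quick ratio excludes only inventory, while some definitions also exclude prepaid expenses.

```python
def liquidity(bs):
    """Hypothetical helper: three liquidity ratios from a balance sheet dict."""
    liabilities = bs["current_liabilities"]  # assumed nonzero
    return {
        "current_ratio": bs["current_assets"] / liabilities,
        # Assumption: quick assets = current assets minus inventory
        "quick_ratio": (bs["current_assets"] - bs["inventory"]) / liabilities,
        "cash_ratio": bs["cash_and_equivalents"] / liabilities,
    }


# Illustrative balance sheet figures
balance_sheet = {"current_assets": 400, "inventory": 150,
                 "cash_and_equivalents": 100, "current_liabilities": 200}
print(liquidity(balance_sheet))
# {'current_ratio': 2.0, 'quick_ratio': 1.25, 'cash_ratio': 0.5}
```

A wide gap between the current and quick ratios shows how much of the short-term coverage depends on selling inventory.
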
## Scripts

- `calculate_ratios.py`: Calculates all financial ratios
- `interpret_ratios.py`: Interprets the ratios and compares them with benchmarks

## Best Practices

1. Validate data completeness before running calculations
2. Handle missing values explicitly: substitute industry averages or exclude the affected ratios
3. Consider industry context when interpreting ratios
4. Compare multiple periods to support trend analysis
5. Flag unusual or concerning ratios
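
The validation, missing-value, and flagging practices above can be sketched together. This version takes the exclusion route for missing inputs. The names and the thresholds in `FLAG_BELOW` are illustrative assumptions; real cutoffs depend on the industry.

```python
# Hypothetical mapping: ratio name -> (numerator field, denominator field)
RATIO_INPUTS = {
    "current_ratio": ("current_assets", "current_liabilities"),
    "interest_coverage": ("ebit", "interest_expense"),
}
# Assumption: placeholder thresholds, not industry standards
FLAG_BELOW = {"current_ratio": 1.0, "interest_coverage": 1.5}


def validate_and_flag(data):
    """Return computed ratios, excluded ratio names, and flagged ratio names."""
    ratios, excluded, flagged = {}, [], []
    for name, (num, den) in RATIO_INPUTS.items():
        # Exclude when an input is missing or the denominator is zero
        if data.get(num) is None or not data.get(den):
            excluded.append(name)
            continue
        ratios[name] = data[num] / data[den]
        if ratios[name] < FLAG_BELOW[name]:
            flagged.append(name)
    return ratios, excluded, flagged


# Illustrative data with interest expense missing
data = {"current_assets": 150, "current_liabilities": 200,
        "ebit": 90, "interest_expense": None}
print(validate_and_flag(data))
# ({'current_ratio': 0.75}, ['interest_coverage'], ['current_ratio'])
```

Returning the excluded names keeps data gaps visible in the report instead of silently dropping them.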

## Limitations

- Results are only as accurate as the input financial data
- Industry benchmarks are general guidelines, not fixed thresholds
- Some ratios do not apply to every industry
- Historical data doesn't guarantee future performance
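
As one case of a ratio that may not apply, inventory turnover is undefined for a business that holds no inventory. A minimal sketch with a hypothetical helper and illustrative figures, assuming turnover is cost of goods sold over average inventory:

```python
def inventory_turnover(cogs, opening_inventory, closing_inventory):
    """Hypothetical helper: COGS / average inventory, or None if not applicable."""
    average_inventory = (opening_inventory + closing_inventory) / 2
    # No inventory means the ratio does not apply, so avoid reporting a number
    return cogs / average_inventory if average_inventory else None


print(inventory_turnover(600, 90, 110))  # 6.0
print(inventory_turnover(600, 0, 0))     # None
```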
