# Brand Guidelines Reference

## Quick Reference Card

### Must-Have Elements
- ✅ Company logo on first page/slide
- ✅ Correct brand colors (no variations)
- ✅ Approved fonts only
- ✅ Consistent formatting throughout
- ✅ Professional tone of voice

### Never Use
- ❌ Competitor logos or references
- ❌ Unapproved colors or gradients
- ❌ Decorative or script fonts
- ❌ Pixelated or stretched logos
- ❌ Informal language or slang

## Color Codes Reference

### For Digital (RGB/Hex)
| Color Name | Hex Code | RGB | Usage |
|------------|----------|-----|-------|
| Acme Blue | #0066CC | 0, 102, 204 | Primary headers, CTAs |
| Acme Navy | #003366 | 0, 51, 102 | Body text, secondary |
| Success Green | #28A745 | 40, 167, 69 | Positive values |
| Warning Amber | #FFC107 | 255, 193, 7 | Warnings, attention |
| Error Red | #DC3545 | 220, 53, 69 | Errors, negative values |
| Neutral Gray | #6C757D | 108, 117, 125 | Muted text |
| Light Gray | #F8F9FA | 248, 249, 250 | Backgrounds |
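
The table above can double as an allow-list when generating documents programmatically. This is a minimal sketch: the names `PALETTE`, `hex_to_rgb`, and `is_approved` are hypothetical, and treating white as approved is an assumption based on its use for text on blue backgrounds.

```python
# Hex codes copied from the digital color table (the dict name is hypothetical).
PALETTE = {
    "Acme Blue": "#0066CC",
    "Acme Navy": "#003366",
    "Success Green": "#28A745",
    "Warning Amber": "#FFC107",
    "Error Red": "#DC3545",
    "Neutral Gray": "#6C757D",
    "Light Gray": "#F8F9FA",
}
# Assumption: white is allowed, since it is prescribed for text on blue.
EXTRA_ALLOWED = {"#FFFFFF"}


def hex_to_rgb(code: str) -> tuple:
    """Convert '#RRGGBB' to an (r, g, b) tuple of integers in 0..255."""
    digits = code.lstrip("#")
    if len(digits) != 6:
        raise ValueError(f"expected #RRGGBB, got {code!r}")
    return tuple(int(digits[i:i + 2], 16) for i in (0, 2, 4))


def is_approved(code: str) -> bool:
    """Return True only for an exact, case-insensitive palette match."""
    allowed = set(PALETTE.values()) | EXTRA_ALLOWED
    return code.upper() in allowed


print(hex_to_rgb(PALETTE["Acme Blue"]))  # (0, 102, 204)
print(is_approved("#0000FF"))            # False: generic blue
```

The match is exact on purpose, because the guidelines allow no color variations.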

### For Print (CMYK)
| Color Name | CMYK | Pantone |
|------------|------|---------|
| Acme Blue | 100, 50, 0, 20 | 2935 C |
| Acme Navy | 100, 50, 0, 60 | 2965 C |
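
The CMYK values above match what a simple, profile-free RGB-to-CMYK conversion gives for the two digital colors. The sketch below shows that arithmetic; `rgb_to_cmyk` is a hypothetical helper.

```python
def rgb_to_cmyk(r: int, g: int, b: int) -> tuple:
    """Naive RGB-to-CMYK conversion (no ICC profile), in whole percentages.

    Hypothetical helper for illustration only.
    """
    brightest = max(r, g, b)
    if brightest == 0:
        return (0, 0, 0, 100)  # pure black: avoid dividing by zero
    k = 1 - brightest / 255  # black ink covers what the brightest channel lacks
    # Each ink is the shortfall of its channel relative to the brightest one.
    c, m, y = (1 - channel / brightest for channel in (r, g, b))
    return tuple(round(value * 100) for value in (c, m, y, k))


print(rgb_to_cmyk(0, 102, 204))  # (100, 50, 0, 20): Acme Blue
print(rgb_to_cmyk(0, 51, 102))   # (100, 50, 0, 60): Acme Navy
```

This formula ignores ink, paper, and press characteristics, so print jobs should use the table values or Pantone references rather than computed ones.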

## Document Templates

### Email Signature
```
[Name]
[Title]
Acme Corporation | Innovation Through Excellence
[Phone] | [Email]
www.acmecorp.example
```

### Slide Footer
```
© 2025 Acme Corporation | Confidential | Page [X]
```

### Report Header
```
[Logo]     [Document Title]     Page [X] of [Y]
```
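
The bracketed fields in these templates can be filled in automatically. A minimal sketch, assuming every `[Field]` is a text placeholder; the `fill_template` helper and the sample page numbers and title are hypothetical.

```python
import re

SLIDE_FOOTER = "© 2025 Acme Corporation | Confidential | Page [X]"
PLACEHOLDER = re.compile(r"\[([^\]]+)\]")  # captures the text inside [...]


def fill_template(template: str, values: dict) -> str:
    """Replace each [Field] with values['Field'] (hypothetical helper).

    Raises KeyError if a field has no value, so no bracket is left unfilled.
    """
    return PLACEHOLDER.sub(lambda match: str(values[match.group(1)]), template)


# Sample values are made up for illustration.
print(fill_template(SLIDE_FOOTER, {"X": 3}))
# © 2025 Acme Corporation | Confidential | Page 3
print(fill_template("[Document Title] Page [X] of [Y]",
                    {"Document Title": "Proposal", "X": 1, "Y": 8}))
# Proposal Page 1 of 8
```

`[Logo]` in the report header is an image slot, so it would be placed by the document tool rather than substituted as text.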

## Accessibility Standards

### Color Contrast
- Text on white background: Use Acme Navy (#003366)
- Text on blue background: Use white (#FFFFFF)
- Minimum contrast ratio: 4.5:1 for body text
- Minimum contrast ratio: 3:1 for large text
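
The 4.5:1 and 3:1 thresholds match WCAG 2 level AA. Assuming the same WCAG definition of contrast ratio applies here, a color pair can be checked as sketched below; the function names are hypothetical.

```python
def relative_luminance(hex_code: str) -> float:
    """WCAG 2 relative luminance of an sRGB color written as '#RRGGBB'."""
    digits = hex_code.lstrip("#")
    channels = [int(digits[i:i + 2], 16) / 255 for i in (0, 2, 4)]
    # Undo sRGB gamma encoding to get linear light for each channel.
    r, g, b = (
        c / 12.92 if c <= 0.04045 else ((c + 0.055) / 1.055) ** 2.4
        for c in channels
    )
    return 0.2126 * r + 0.7152 * g + 0.0722 * b


def contrast_ratio(first: str, second: str) -> float:
    """Ratio from 1 (identical) to 21 (black on white); order is irrelevant."""
    darker, lighter = sorted(map(relative_luminance, (first, second)))
    return (lighter + 0.05) / (darker + 0.05)


def meets_minimum(text: str, background: str, large: bool = False) -> bool:
    """Apply 3:1 for large text and 4.5:1 for body text (hypothetical helper)."""
    return contrast_ratio(text, background) >= (3.0 if large else 4.5)


print(meets_minimum("#003366", "#FFFFFF"))  # True: Acme Navy on white
print(meets_minimum("#FFFFFF", "#0066CC"))  # True: white on Acme Blue
print(meets_minimum("#FFC107", "#FFFFFF"))  # False: Warning Amber on white
```

Under this formula, Warning Amber on white comes out near 1.6:1, which suggests it works better as a fill or accent than as a text color.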

### Font Sizes
- Minimum body text: 11pt (print), 14px (digital)
- Minimum caption text: 9pt (print), 12px (digital)
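
These minimums can be encoded as a small lookup so that undersized text is caught before export. A minimal sketch, assuming sizes are given in points for print and pixels for digital; the names and the `role`/`medium` keys are hypothetical.

```python
# (role, medium) -> minimum size; points for print, pixels for digital.
# The key names are hypothetical; the numbers come from the list above.
MIN_FONT_SIZE = {
    ("body", "print"): 11,
    ("body", "digital"): 14,
    ("caption", "print"): 9,
    ("caption", "digital"): 12,
}


def font_size_ok(size: float, role: str, medium: str) -> bool:
    """Return True if size is at or above the minimum for this role and medium."""
    return size >= MIN_FONT_SIZE[(role, medium)]


print(font_size_ok(12, "caption", "digital"))  # True
print(font_size_ok(12, "body", "digital"))     # False: needs at least 14px
```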

## File Naming Conventions

### Standard Format
```
YYYY-MM-DD_DocumentType_Version_Status.ext
```

### Examples
- `2025-01-15_QuarterlyReport_v2_FINAL.pptx`
- `2025-01-15_BudgetAnalysis_v1_DRAFT.xlsx`
- `2025-01-15_Proposal_v3_APPROVED.pdf`
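
The naming pattern can be checked with a regular expression plus a calendar check. This sketch checks the standard format: a date, a document type, a version, and a status separated by underscores, followed by an extension. The function name is hypothetical.

```python
import re
from datetime import date

# Standard format: YYYY-MM-DD_DocumentType_Version_Status.ext
FILENAME = re.compile(
    r"(?P<date>\d{4}-\d{2}-\d{2})"
    r"_(?P<doc_type>[^_]+)"
    r"_(?P<version>[^_]+)"
    r"_(?P<status>[^_.]+)"
    r"\.(?P<ext>[^.]+)"
)


def is_valid_filename(name: str) -> bool:
    """Check the overall pattern, then confirm the date really exists."""
    match = FILENAME.fullmatch(name)
    if match is None:
        return False
    try:
        date.fromisoformat(match["date"])  # rejects dates such as 2025-02-30
    except ValueError:
        return False
    return True


print(is_valid_filename("2025-01-15_Proposal_v3_APPROVED.pdf"))  # True
print(is_valid_filename("Proposal_final.pdf"))                   # False
```

Putting the ISO date first means an alphabetical file listing is also a chronological one.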

## Common Mistakes to Avoid

1. **Wrong Blue**: Use Acme Blue (#0066CC), not a generic blue
2. **Stretched Logo**: Always maintain the logo's aspect ratio
3. **Too Many Colors**: Stick to the approved palette
4. **Inconsistent Fonts**: Don't mix font families
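5. **Missing Logo**: Always include the logo on the first page or slide
6. **Wrong Date Format**: Use "Month DD, YYYY" unless a regional format applies (see International Considerations); file names use YYYY-MM-DD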
7. **Decimal Places**: Be consistent (currency: 2, percentage: 1)
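
The stretched-logo and decimal-place mistakes are easy to prevent in code. A minimal sketch, assuming percentages are stored as fractions (0.25 means 25%) and amounts are non-negative US dollars; the helper names and the sample logo dimensions are hypothetical.

```python
def fit_logo(width: float, height: float, max_w: float, max_h: float) -> tuple:
    """Scale a logo to fit a box, using one factor so the aspect ratio holds."""
    scale = min(max_w / width, max_h / height)
    return (width * scale, height * scale)


def format_currency(amount: float) -> str:
    """Two decimal places; assumes a non-negative US dollar amount."""
    return f"${amount:,.2f}"


def format_percentage(fraction: float) -> str:
    """One decimal place; assumes the input is a fraction, not a percent."""
    return f"{fraction:.1%}"


print(fit_logo(400, 100, 200, 200))  # (200.0, 50.0): still 4:1
print(format_currency(1234.5))       # $1,234.50
print(format_percentage(0.25))       # 25.0%
```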

## Department-Specific Guidelines

### Finance
- Always right-align numbers in tables
- Use parentheses for negative values: ($1,234)
- Include data source citations
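
The alignment and negative-value rules can be combined for a plain-text column as sketched below. The helper names and sample amounts are hypothetical, and two choices are assumptions: rounding half up, and padding non-negative values with a trailing space so their digits line up with values in parentheses.

```python
from decimal import ROUND_HALF_UP, Decimal


def accounting_format(value: Decimal) -> str:
    """Format dollars with two decimals and parentheses for negatives."""
    # Assumption: round half up to the nearest cent.
    cents = value.quantize(Decimal("0.01"), rounding=ROUND_HALF_UP)
    text = f"${abs(cents):,.2f}"
    # Assumption: a trailing space stands in for the closing parenthesis.
    return f"({text})" if cents < 0 else f"{text} "


def right_aligned_column(values: list) -> list:
    """Right-align formatted values to the width of the longest one."""
    cells = [accounting_format(value) for value in values]
    width = max(len(cell) for cell in cells)
    return [cell.rjust(width) for cell in cells]


# Sample amounts are made up for illustration.
for row in right_aligned_column([Decimal("98765.4"), Decimal("-1234"), Decimal("12.5")]):
    print(row)
```

`Decimal` is used instead of `float` so that cent values round exactly as written.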

### Marketing
- May use the full secondary color palette
- May include approved imagery
- Follow social-media-specific guidelines when applicable

### Legal
- Use numbered sections (1.0, 1.1, 1.2)
- Include document control information
- Apply "Confidential" watermark when needed

## International Considerations

### Date Formats by Region
- **US**: Month DD, YYYY (January 15, 2025)
- **UK**: DD Month YYYY (15 January 2025)
- **ISO**: YYYY-MM-DD (2025-01-15)
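
The three date formats can be produced from one function. A minimal sketch with a hypothetical `format_date` helper; it assumes `DD` means a zero-padded day (05, not 5) and hard-codes English month names so the output does not depend on the system locale.

```python
from datetime import date

MONTHS = (
    "January", "February", "March", "April", "May", "June", "July",
    "August", "September", "October", "November", "December",
)


def format_date(day: date, region: str) -> str:
    """Format a date for 'US', 'UK', or 'ISO' (hypothetical helper)."""
    month = MONTHS[day.month - 1]
    dd = f"{day.day:02d}"  # assumption: DD is zero-padded
    if region == "US":
        return f"{month} {dd}, {day.year}"
    if region == "UK":
        return f"{dd} {month} {day.year}"
    if region == "ISO":
        return day.isoformat()
    raise ValueError(f"unknown region: {region}")


print(format_date(date(2025, 1, 15), "US"))   # January 15, 2025
print(format_date(date(2025, 1, 15), "UK"))   # 15 January 2025
print(format_date(date(2025, 1, 15), "ISO"))  # 2025-01-15
```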

### Currency Display
- **USD**: $1,234.56
- **EUR**: €1.234,56
- **GBP**: £1,234.56
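
USD and GBP share the same separators, while EUR swaps the comma and the period. The sketch below reproduces the three displays; `format_money` is a hypothetical helper, and rounding half up and placing a minus sign before the symbol are assumptions.

```python
from decimal import ROUND_HALF_UP, Decimal

SYMBOLS = {"USD": "$", "EUR": "€", "GBP": "£"}
SWAP_SEPARATORS = str.maketrans(",.", ".,")  # 1,234.56 -> 1.234,56


def format_money(amount: Decimal, currency: str) -> str:
    """Format an amount in the brand style for USD, EUR, or GBP."""
    # Assumption: round half up to two decimal places.
    rounded = amount.quantize(Decimal("0.01"), rounding=ROUND_HALF_UP)
    digits = f"{abs(rounded):,.2f}"
    if currency == "EUR":
        digits = digits.translate(SWAP_SEPARATORS)
    sign = "-" if rounded < 0 else ""  # assumption: minus before the symbol
    return f"{sign}{SYMBOLS[currency]}{digits}"


print(format_money(Decimal("1234.56"), "USD"))  # $1,234.56
print(format_money(Decimal("1234.56"), "EUR"))  # €1.234,56
print(format_money(Decimal("1234.56"), "GBP"))  # £1,234.56
```

Finance documents would wrap negative amounts in parentheses instead of using the minus sign.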

## Version History

| Version | Date | Changes |
|---------|------|---------|
| 2.0 | Jan 2025 | Added digital color codes |
| 1.5 | Oct 2024 | Updated font guidelines |
| 1.0 | Jan 2024 | Initial brand guidelines |

## Contact for Questions

**Brand Team**
- Email: brand@acmecorp.example
- Slack: #brand-guidelines

**For Exceptions**
- Submit a request to the brand team with a business justification