---
name: applying-brand-guidelines
description: This skill applies consistent corporate branding and styling (colors, fonts, layouts, and messaging) to all generated documents
---

# Corporate Brand Guidelines Skill

This skill ensures all generated documents adhere to corporate brand standards for consistent, professional communication.

## Brand Identity

### Company: Acme Corporation

- **Tagline**: "Innovation Through Excellence"
- **Industry**: Technology Solutions

## Visual Standards

### Color Palette

**Primary Colors**:
- **Acme Blue**: #0066CC (RGB: 0, 102, 204) - Headers, primary buttons
- **Acme Navy**: #003366 (RGB: 0, 51, 102) - Text, accents
- **White**: #FFFFFF (RGB: 255, 255, 255) - Backgrounds, reverse text

**Secondary Colors**:
- **Success Green**: #28A745 (RGB: 40, 167, 69) - Positive metrics
- **Warning Amber**: #FFC107 (RGB: 255, 193, 7) - Cautions
- **Error Red**: #DC3545 (RGB: 220, 53, 69) - Negative values
- **Neutral Gray**: #6C757D (RGB: 108, 117, 125) - Secondary text
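
Some document libraries take hex strings and others take RGB triples, so it can help to store each color once and derive the other form. The following is a minimal sketch: the hex values come from the palette, while the key names, the helper functions, and the choice of Acme Navy for a zero value are assumptions.

```python
# Hex values come from the palette; the key names are assumptions.
BRAND_COLORS = {
    "acme_blue": "#0066CC",
    "acme_navy": "#003366",
    "white": "#FFFFFF",
    "success_green": "#28A745",
    "warning_amber": "#FFC107",
    "error_red": "#DC3545",
    "neutral_gray": "#6C757D",
}


def hex_to_rgb(hex_color: str) -> tuple[int, int, int]:
    """Hypothetical helper: convert '#RRGGBB' to an (R, G, B) triple."""
    digits = hex_color.lstrip("#")
    if len(digits) != 6:
        raise ValueError(f"expected six hex digits, got {hex_color!r}")
    return int(digits[0:2], 16), int(digits[2:4], 16), int(digits[4:6], 16)


def metric_color(value: float) -> str:
    """Hypothetical helper: green for positive metrics, red for negative values."""
    if value > 0:
        return BRAND_COLORS["success_green"]
    if value < 0:
        return BRAND_COLORS["error_red"]
    return BRAND_COLORS["acme_navy"]  # Assumption: zero uses the text color.


print(hex_to_rgb(BRAND_COLORS["acme_blue"]))  # (0, 102, 204)
```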

### Typography

**Primary Font Family**: Segoe UI, system-ui, -apple-system, sans-serif

**Font Hierarchy**:
- **H1**: 32pt, Bold, Acme Blue
- **H2**: 24pt, Semibold, Acme Navy
- **H3**: 18pt, Semibold, Acme Navy
- **Body**: 11pt, Regular, Acme Navy
- **Caption**: 9pt, Regular, Neutral Gray
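
One way to keep the hierarchy consistent is to encode it as a lookup table. This sketch assumes CSS output and maps Regular, Semibold, and Bold to the CSS weights 400, 600, and 700; `TextStyle` and `to_css` are hypothetical names.

```python
from dataclasses import dataclass

FONT_STACK = '"Segoe UI", system-ui, -apple-system, sans-serif'


@dataclass(frozen=True)
class TextStyle:
    """Hypothetical container for one level of the font hierarchy."""
    size_pt: int
    weight: int  # CSS weight: 400 Regular, 600 Semibold, 700 Bold
    color: str


TEXT_STYLES = {
    "h1": TextStyle(32, 700, "#0066CC"),      # Acme Blue
    "h2": TextStyle(24, 600, "#003366"),      # Acme Navy
    "h3": TextStyle(18, 600, "#003366"),      # Acme Navy
    "body": TextStyle(11, 400, "#003366"),    # Acme Navy
    "caption": TextStyle(9, 400, "#6C757D"),  # Neutral Gray
}


def to_css(level: str) -> str:
    """Hypothetical helper: render one level as CSS declarations."""
    style = TEXT_STYLES[level]
    return (
        f"font-family: {FONT_STACK}; font-size: {style.size_pt}pt; "
        f"font-weight: {style.weight}; color: {style.color};"
    )


print(to_css("h1"))
```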

### Logo Usage

- Position: Top-left corner of the first page or slide
- Size: 120px wide (maintain aspect ratio)
- Clear space: Minimum 20px padding on all sides
- Never distort or rotate the logo, and never apply effects to it
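
Because only the width is fixed, the height has to be derived from the source image. A minimal sketch, assuming a top-left origin and the minimum clear space measured from the page edge; `logo_placement` and the 600x200px source size are illustrative assumptions.

```python
LOGO_WIDTH_PX = 120
CLEAR_SPACE_PX = 20


def logo_placement(source_width: int, source_height: int) -> dict[str, int]:
    """Hypothetical helper: size the logo and reserve its clear space."""
    if source_width <= 0 or source_height <= 0:
        raise ValueError("source dimensions must be positive")
    # Scale the height by the same factor as the width to keep the aspect ratio.
    height = round(LOGO_WIDTH_PX * source_height / source_width)
    return {
        "x": CLEAR_SPACE_PX,  # Assumption: offset measured from the page edge.
        "y": CLEAR_SPACE_PX,
        "width": LOGO_WIDTH_PX,
        "height": height,
        # Area no other element may enter: the logo plus padding on both sides.
        "reserved_width": LOGO_WIDTH_PX + 2 * CLEAR_SPACE_PX,
        "reserved_height": height + 2 * CLEAR_SPACE_PX,
    }


placement = logo_placement(600, 200)  # Hypothetical source image size.
print(placement["width"], placement["height"])  # 120 40
```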

## Document Standards

### PowerPoint Presentations

**Slide Templates**:
1. **Title Slide**: Company logo, presentation title, date, presenter
2. **Section Divider**: Section title on an Acme Blue background
3. **Content Slide**: Title bar with an Acme Blue background, white content area
4. **Data Slide**: Charts and graphs drawn in the brand color palette

**Layout Rules**:
- Margins: 0.5 inches on all sides
- Title position: Top 15% of slide
- Bullet indentation: 0.25 inches per level
- Maximum 6 bullet points per slide
- Charts use brand colors exclusively
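
PowerPoint files measure positions in English Metric Units (EMU, 914,400 per inch), so the layout rules can be turned into coordinates. This sketch assumes a 16:9 slide of 12,192,000 x 6,858,000 EMU and that top-level bullets (level 0) start at the margin; the function names are hypothetical.

```python
EMU_PER_INCH = 914_400
SLIDE_W, SLIDE_H = 12_192_000, 6_858_000  # Assumption: 16:9 slide size.
MARGIN = EMU_PER_INCH // 2                # 0.5 inches on all sides
INDENT = EMU_PER_INCH // 4                # 0.25 inches per bullet level
TITLE_BOTTOM = SLIDE_H * 15 // 100        # Title stays in the top 15%
MAX_BULLETS = 6


def title_box() -> tuple[int, int, int, int]:
    """Hypothetical helper: (left, top, width, height) of the title."""
    return MARGIN, MARGIN, SLIDE_W - 2 * MARGIN, TITLE_BOTTOM - MARGIN


def content_box() -> tuple[int, int, int, int]:
    """Hypothetical helper: area between the title zone and the bottom margin."""
    return MARGIN, TITLE_BOTTOM, SLIDE_W - 2 * MARGIN, SLIDE_H - MARGIN - TITLE_BOTTOM


def bullet_left(level: int) -> int:
    """Left edge of a bullet. Assumption: level 0 sits on the margin."""
    return MARGIN + level * INDENT


def split_bullets(bullets: list[str]) -> list[list[str]]:
    """Spread bullets over as many slides as the six-bullet limit requires."""
    return [bullets[i:i + MAX_BULLETS] for i in range(0, len(bullets), MAX_BULLETS)]


slides = split_bullets([f"Point {n}" for n in range(1, 9)])
print([len(slide) for slide in slides])  # [6, 2]
```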

### Excel Spreadsheets

**Formatting Standards**:
- **Headers**: Row 1, Bold, White text on Acme Blue background
- **Subheaders**: Bold, Acme Navy text
- **Data cells**: Regular, Acme Navy text
- **Borders**: Thin, Neutral Gray
- **Alternating rows**: Light gray (#F8F9FA) for readability
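
The formatting standards can be expressed as a function from row number to style, independent of any spreadsheet library. In this sketch, `row_style`, its keys, and the choice to shade odd-numbered rows are assumptions.

```python
def row_style(row: int, is_subheader: bool = False) -> dict[str, object]:
    """Hypothetical helper: style for a 1-indexed spreadsheet row."""
    # Every cell gets a thin Neutral Gray border.
    style: dict[str, object] = {"border": "thin", "border_color": "#6C757D"}
    if row == 1:
        # Header row: bold white text on Acme Blue.
        style.update(bold=True, color="#FFFFFF", fill="#0066CC")
    else:
        # Assumption: odd rows are shaded, so row 2 is white and row 3 is gray.
        fill = "#F8F9FA" if row % 2 == 1 else "#FFFFFF"
        style.update(bold=is_subheader, color="#003366", fill=fill)
    return style


print([row_style(r)["fill"] for r in range(1, 5)])
# ['#0066CC', '#FFFFFF', '#F8F9FA', '#FFFFFF']
```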

**Chart Defaults**:
- Primary series: Acme Blue
- Secondary series: Success Green
- Gridlines: Neutral Gray, 0.5pt
- No 3D effects or gradients
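
The defaults name colors for two series only. A possible way to apply them is sketched here; `chart_config`, its keys, and the decision to reject a third series rather than guess a color are assumptions.

```python
SERIES_COLORS = ["#0066CC", "#28A745"]  # Acme Blue, then Success Green


def chart_config(series_names: list[str]) -> dict[str, object]:
    """Hypothetical helper: library-neutral chart settings."""
    if len(series_names) > len(SERIES_COLORS):
        # Assumption: fail loudly, since no third series color is defined.
        raise ValueError("only primary and secondary series colors are defined")
    return {
        "series": dict(zip(series_names, SERIES_COLORS)),
        "gridlines": {"color": "#6C757D", "width_pt": 0.5},  # Neutral Gray
        "three_d": False,
        "gradient": False,
    }


config = chart_config(["Actual", "Target"])  # Hypothetical series names.
print(config["series"])  # {'Actual': '#0066CC', 'Target': '#28A745'}
```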

### PDF Documents

**Page Layout**:
- **Header**: Company logo left, document title center, page number right
- **Footer**: Copyright notice left, date center, classification right
- **Margins**: 1 inch on all sides
- **Line spacing**: 1.15
- **Paragraph spacing**: 12pt after each paragraph

**Section Formatting** (PDF heading sizes are smaller than the general H1 and H2 sizes):
- Main headings: Acme Blue, 16pt, bold
- Subheadings: Acme Navy, 14pt, semibold
- Body text: Acme Navy, 11pt, regular
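
PDF layout is usually specified in points (72 per inch), so the margins and line spacing need converting. This sketch assumes US Letter paper and reads "1.15" as a multiple of the font size; `body_frame` and `paragraph_style` are hypothetical names.

```python
PT_PER_INCH = 72
PAGE_W, PAGE_H = 612, 792  # Assumption: US Letter, 8.5 x 11 inches.
MARGIN_PT = 1 * PT_PER_INCH
LINE_SPACING = 1.15

# (size in points, weight, color) for each PDF text level.
PDF_LEVELS = {
    "heading": (16, "bold", "#0066CC"),         # Acme Blue
    "subheading": (14, "semibold", "#003366"),  # Acme Navy
    "body": (11, "regular", "#003366"),         # Acme Navy
}


def body_frame() -> tuple[int, int]:
    """Hypothetical helper: width and height left inside the margins."""
    return PAGE_W - 2 * MARGIN_PT, PAGE_H - 2 * MARGIN_PT


def paragraph_style(level: str) -> dict[str, object]:
    """Hypothetical helper: point-based style for one text level."""
    size, weight, color = PDF_LEVELS[level]
    return {
        "size": size,
        "weight": weight,
        "color": color,
        # Assumption: baseline-to-baseline distance is font size x 1.15.
        "leading": round(size * LINE_SPACING, 2),
        "space_after": 12,
    }


print(body_frame())  # (468, 648)
```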

## Content Guidelines

### Tone of Voice

- **Professional**: Formal but approachable
- **Clear**: Avoid jargon and use simple language
- **Active**: Use active voice and action-oriented wording
- **Positive**: Focus on solutions and benefits

### Standard Phrases

**Opening Statements**:
- "At Acme Corporation, we..."
- "Our commitment to innovation..."
- "Delivering excellence through..."

**Closing Statements**:
- "Thank you for your continued partnership."
- "We look forward to serving your needs."
- "Together, we achieve excellence."

### Data Presentation

**Numbers**:
- Thousands: X,XXX format (comma separators)
- Currency: $X,XXX.XX format
- Percentages: XX.X% (one decimal)
- Dates: Month DD, YYYY
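
These formats map closely onto Python's built-in format specifiers. A minimal sketch with hypothetical helper names, assuming half-up rounding for currency, a leading minus sign for negative amounts, percentages passed as ratios, a zero-padded day, and an English locale for month names.

```python
from datetime import date
from decimal import ROUND_HALF_UP, Decimal


def format_number(value: int) -> str:
    """Comma separators for thousands."""
    return f"{value:,}"


def format_currency(amount: Decimal) -> str:
    """$X,XXX.XX. Assumptions: half-up rounding, minus sign before the $."""
    cents = amount.quantize(Decimal("0.01"), rounding=ROUND_HALF_UP)
    sign = "-" if cents < 0 else ""
    return f"{sign}${abs(cents):,.2f}"


def format_percent(ratio: float) -> str:
    """XX.X%. Assumption: the input is a ratio, so 0.1234 means 12.34%."""
    return f"{ratio:.1%}"


def format_date(day: date) -> str:
    """Month DD, YYYY. Assumption: English locale; %d zero-pads the day."""
    return day.strftime("%B %d, %Y")


print(format_currency(Decimal("1234.5")))  # $1,234.50
print(format_percent(0.1234))              # 12.3%
```

`Decimal` is used for currency so that amounts round on their exact decimal value rather than a binary approximation.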

**Tables**:
- Headers in Acme Blue
- Alternating row colors
- Right-align numbers
- Left-align text
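
The table rules can be sketched as a small HTML renderer that picks alignment from each value's type. HTML output, the helper names, and the sample rows are assumptions, and the white header text and #F8F9FA row shading are borrowed from the Excel standards.

```python
from html import escape


def render_cell(value: object) -> str:
    """Hypothetical helper: right-align numbers, left-align everything else."""
    if isinstance(value, (int, float)) and not isinstance(value, bool):
        return f'<td style="text-align:right">{value:,}</td>'
    return f'<td style="text-align:left">{escape(str(value))}</td>'


def render_table(headers: list[str], rows: list[list[object]]) -> str:
    """Hypothetical helper: Acme Blue header row, alternating row fills."""
    head = "".join(f"<th>{escape(h)}</th>" for h in headers)
    lines = ["<table>", f'<tr style="background:#0066CC;color:#FFFFFF">{head}</tr>']
    for index, row in enumerate(rows):
        # Assumption: the first data row is white, the second is shaded.
        fill = "#F8F9FA" if index % 2 else "#FFFFFF"
        cells = "".join(render_cell(value) for value in row)
        lines.append(f'<tr style="background:{fill}">{cells}</tr>')
    lines.append("</table>")
    return "\n".join(lines)


# Placeholder rows for illustration only.
table = render_table(["Region", "Units"], [["North", 12500], ["South", 980]])
print(table)
```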

## Quality Standards

### Before Finalizing

Always ensure that:
1. The logo is properly placed and sized
2. All colors match the brand palette exactly
3. Fonts are consistent throughout
4. The text has no typos or grammatical errors
5. Data is accurately presented
6. The tone stays professional
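
The palette check (item 2) lends itself to automation. This is a rough sketch, not the logic of `validate_brand.py`: it assumes the document is available as markup with six-digit `#RRGGBB` colors, treats the Excel row shading (#F8F9FA) as approved, and uses a hypothetical `off_palette_colors` helper.

```python
import re

APPROVED_COLORS = {
    "#0066CC", "#003366", "#FFFFFF",             # Primary colors
    "#28A745", "#FFC107", "#DC3545", "#6C757D",  # Secondary colors
    "#F8F9FA",  # Assumption: alternating-row gray counts as approved.
}

# Matches six-digit hex colors only; rgb() values and named colors are not seen.
HEX_COLOR = re.compile(r"#[0-9A-Fa-f]{6}\b")


def off_palette_colors(markup: str) -> list[str]:
    """Hypothetical helper: list hex colors that are not in the palette."""
    found = {color.upper() for color in HEX_COLOR.findall(markup)}
    return sorted(found - APPROVED_COLORS)


sample = "h1 { color: #0066cc; } .note { color: #0066CD; }"
print(off_palette_colors(sample))  # ['#0066CD']
```

Comparing exact values catches near-misses such as #0066CD that are hard to spot by eye.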

### Prohibited Elements

Never use:
- Clip art or stock photos without approval
- Comic Sans, Papyrus, or decorative fonts
- Rainbow colors or gradients
- Animations or transitions (unless specified)
- Competitor branding or references
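
Several of these prohibitions could be screened mechanically once the document's properties are extracted. The sketch below assumes a hypothetical `DocumentSummary` filled in by some other step and a caller-supplied competitor list; judging whether a font is "decorative" or a color scheme is "rainbow" is left to a reviewer.

```python
from dataclasses import dataclass, field

BANNED_FONTS = ("comic sans", "papyrus")


@dataclass
class DocumentSummary:
    """Hypothetical summary of extracted document properties."""
    text: str = ""
    fonts: list[str] = field(default_factory=list)
    unapproved_images: list[str] = field(default_factory=list)
    has_gradient: bool = False
    has_animation: bool = False
    animation_specified: bool = False


def prohibited_findings(doc: DocumentSummary, competitors: list[str]) -> list[str]:
    """Hypothetical helper: return one message per violation found."""
    findings = [f"unapproved image: {name}" for name in doc.unapproved_images]
    # Substring match so that variants such as "Comic Sans MS" are caught.
    findings += [
        f"banned font: {font}"
        for font in doc.fonts
        if any(banned in font.lower() for banned in BANNED_FONTS)
    ]
    if doc.has_gradient:
        findings.append("gradient used")
    if doc.has_animation and not doc.animation_specified:
        findings.append("animation not specified")
    findings += [
        f"competitor reference: {name}"
        for name in competitors
        if name.lower() in doc.text.lower()
    ]
    return findings


summary = DocumentSummary(fonts=["Segoe UI", "Comic Sans MS"], has_animation=True)
print(prohibited_findings(summary, competitors=[]))
# ['banned font: Comic Sans MS', 'animation not specified']
```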

## Application Instructions

When creating any document:
1. Start with brand colors and fonts
2. Apply appropriate template structure
3. Include logo on first page/slide
4. Use consistent formatting throughout
5. Review against brand standards
6. Ensure professional appearance

## Scripts

- `apply_brand.py`: Automatically applies brand formatting to documents
- `validate_brand.py`: Checks documents for brand compliance

## Notes

- These guidelines apply to all external communications
- Internal documents may use simplified formatting
- Special projects may be granted exceptions (request approval first)
- Brand guidelines are updated quarterly; check for the latest version
