---
name: creating-financial-models
description: This skill provides an advanced financial modeling suite with DCF analysis, sensitivity testing, Monte Carlo simulations, and scenario planning for investment decisions
---

# Financial Modeling Suite

A financial modeling toolkit for investment analysis, valuation, and risk assessment, built on standard methods: discounted cash flow valuation, sensitivity analysis, Monte Carlo simulation, and scenario planning.

## Core Capabilities

### 1. Discounted Cash Flow (DCF) Analysis
- Build complete DCF models with multiple growth scenarios
- Calculate terminal values using perpetuity growth and exit multiple methods
- Determine the weighted average cost of capital (WACC)
- Generate enterprise and equity valuations
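
The steps above fit together roughly as in this minimal sketch, which assumes end-of-year discounting and a simple net debt bridge from enterprise to equity value. The function names and all figures are hypothetical and are not taken from `dcf_model.py`.

```python
# All function names and figures below are hypothetical.

def wacc(equity, debt, cost_of_equity, pre_tax_cost_of_debt, tax_rate):
    """Weight each capital source by its share of total capital; debt is after tax."""
    total = equity + debt
    after_tax_debt = pre_tax_cost_of_debt * (1 - tax_rate)
    return (equity / total) * cost_of_equity + (debt / total) * after_tax_debt


def tv_perpetuity(final_fcf, rate, growth):
    """Perpetuity growth terminal value, as of the final forecast year."""
    if rate <= growth:
        raise ValueError("discount rate must exceed terminal growth")
    return final_fcf * (1 + growth) / (rate - growth)


def tv_exit_multiple(final_ebitda, multiple):
    """Exit multiple terminal value, as of the final forecast year."""
    return final_ebitda * multiple


def dcf(fcfs, rate, terminal_value, net_debt):
    """Return (enterprise value, equity value), assuming end-of-year cash flows."""
    pv_fcfs = sum(f / (1 + rate) ** t for t, f in enumerate(fcfs, start=1))
    pv_terminal = terminal_value / (1 + rate) ** len(fcfs)
    enterprise = pv_fcfs + pv_terminal
    return enterprise, enterprise - net_debt


fcfs = [100.0, 110.0, 120.0, 128.0, 135.0]  # assumed free cash flows, years 1-5
rate = wacc(800.0, 200.0, 0.11, 0.06, 0.25)
ev_growth, equity_growth = dcf(fcfs, rate, tv_perpetuity(fcfs[-1], rate, 0.02), 150.0)
ev_multiple, equity_multiple = dcf(fcfs, rate, tv_exit_multiple(200.0, 9.0), 150.0)
print(f"WACC {rate:.2%}, EV {ev_growth:,.0f} (growth) vs {ev_multiple:,.0f} (multiple)")
```

Passing the terminal value in as an argument lets both methods share the same discounting code, so any gap between the two results comes from the terminal assumption alone.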

### 2. Sensitivity Analysis
- Test the impact of key assumptions on valuation
- Create data tables for multiple variables
- Generate tornado charts for sensitivity ranking
- Identify critical value drivers
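
One way to build a two-variable data table and a tornado ranking is sketched here. A single-stage perpetuity formula stands in for the full model, and the helper names, base case, and ranges are illustrative assumptions rather than the API of `sensitivity_analysis.py`.

```python
# Hypothetical stand-in model: single-stage perpetuity growth value.
def value(fcf, wacc, growth):
    return fcf * (1 + growth) / (wacc - growth)


def data_table(model, base, row_var, row_vals, col_var, col_vals):
    """Re-evaluate the model over a grid of two inputs, holding the rest at base."""
    return [[model(**{**base, row_var: r, col_var: c}) for c in col_vals]
            for r in row_vals]


def tornado(model, base, ranges):
    """Flex one input at a time and rank inputs by the resulting value swing."""
    rows = []
    for name, (low, high) in ranges.items():
        at_low = model(**{**base, name: low})
        at_high = model(**{**base, name: high})
        rows.append((name, at_low, at_high, abs(at_high - at_low)))
    return sorted(rows, key=lambda row: row[3], reverse=True)


base = {"fcf": 100.0, "wacc": 0.10, "growth": 0.02}  # assumed base case
ranges = {"fcf": (90.0, 110.0), "wacc": (0.09, 0.11), "growth": (0.01, 0.03)}

table = data_table(value, base, "wacc", [0.09, 0.10, 0.11], "growth", [0.01, 0.02, 0.03])
ranking = tornado(value, base, ranges)
for name, at_low, at_high, swing in ranking:
    print(f"{name:>6}: {at_low:8.1f} to {at_high:8.1f} (swing {swing:.1f})")
```

The ranking depends on the ranges chosen, so ranges should be comparably plausible across inputs before the top bar is read as the critical driver.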

### 3. Monte Carlo Simulation
- Run thousands of trials with inputs drawn from probability distributions
- Model uncertainty in key inputs
- Generate confidence intervals for valuations
- Calculate the probability of achieving targets
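
A minimal sketch of such a simulation follows, assuming independent inputs and a single-stage perpetuity valuation. The distributions, their parameters, the target of 1,200, and the `simulate` helper are all hypothetical.

```python
import random
import statistics


def simulate(n_trials, seed=42):
    """Draw inputs n_trials times and return one valuation per draw (hypothetical helper)."""
    rng = random.Random(seed)  # fixed seed keeps runs reproducible
    values = []
    for _ in range(n_trials):
        fcf = rng.gauss(100.0, 10.0)             # assumed normal: mean, std dev
        wacc = rng.triangular(0.08, 0.12, 0.10)  # assumed triangular: low, high, mode
        growth = rng.uniform(0.01, 0.03)         # assumed uniform; always below wacc
        values.append(fcf * (1 + growth) / (wacc - growth))
    return values


values = simulate(5_000)
cuts = statistics.quantiles(values, n=20)  # cut points at 5%, 10%, ..., 95%
interval_90 = (cuts[0], cuts[-1])          # central 90% of simulated valuations
target = 1_200.0                           # assumed target valuation
p_target = sum(v >= target for v in values) / len(values)
print(f"90% interval: {interval_90[0]:,.0f} to {interval_90[1]:,.0f}")
print(f"P(value >= {target:,.0f}) = {p_target:.1%}")
```

The interval here describes the spread of simulated valuations, which is wider than a confidence interval for their mean.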

### 4. Scenario Planning
- Build best-, base-, and worst-case scenarios
- Model different economic environments
- Test strategic alternatives
- Compare outcome probabilities
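
Comparing scenarios usually reduces to probability-weighted arithmetic, as in this sketch. The weights and net present values (NPVs) are made-up figures, and `summarize` is a hypothetical helper.

```python
import math


def summarize(scenarios):
    """Return (expected NPV, std dev, probability of negative NPV); hypothetical helper."""
    if not math.isclose(sum(p for p, _ in scenarios.values()), 1.0):
        raise ValueError("scenario probabilities must sum to 1")
    expected = sum(p * npv for p, npv in scenarios.values())
    variance = sum(p * (npv - expected) ** 2 for p, npv in scenarios.values())
    p_negative = sum(p for p, npv in scenarios.values() if npv < 0)
    return expected, math.sqrt(variance), p_negative


# Assumed (probability, NPV) pairs for each case.
scenarios = {"best": (0.25, 400.0), "base": (0.50, 150.0), "worst": (0.25, -200.0)}
expected, std_dev, p_negative = summarize(scenarios)
print(expected, p_negative)  # 125.0 0.25
```

The expected NPV (125) sits below the base case (150) because the assumed downside is larger than the upside.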

## Input Requirements

### For DCF Analysis
- Historical financial statements (3-5 years)
- Revenue growth assumptions
- Operating margin projections
- Capital expenditure forecasts
- Working capital requirements
- Terminal growth rate or exit multiple
- Discount rate components (risk-free rate, beta, and market risk premium for the cost of equity; cost of debt, tax rate, and capital structure for WACC)
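
To show how these inputs might turn into cash flows and a cost of equity, the sketch below assumes the capital asset pricing model (CAPM) and drives every line item off revenue. The `Inputs` fields, the tax and depreciation rates, and all numbers are illustrative assumptions.

```python
from dataclasses import dataclass


@dataclass
class Inputs:
    """Hypothetical input set; *_pct fields are fractions of revenue."""
    revenue: float      # latest historical revenue
    growth_rates: list  # one growth rate per forecast year
    ebit_margin: float
    tax_rate: float
    da_pct: float       # depreciation and amortization
    capex_pct: float
    nwc_pct: float      # net working capital


def cost_of_equity(risk_free, beta, market_premium):
    """CAPM: risk-free rate plus beta times the market risk premium."""
    return risk_free + beta * market_premium


def project_fcf(x):
    """Unlevered FCF = EBIT * (1 - tax) + D&A - capex - increase in NWC."""
    fcfs, prior = [], x.revenue
    for g in x.growth_rates:
        revenue = prior * (1 + g)
        nopat = revenue * x.ebit_margin * (1 - x.tax_rate)
        nwc_increase = (revenue - prior) * x.nwc_pct
        fcfs.append(nopat + revenue * (x.da_pct - x.capex_pct) - nwc_increase)
        prior = revenue
    return fcfs


inputs = Inputs(1000.0, [0.10, 0.08, 0.06], 0.20, 0.25, 0.04, 0.05, 0.10)  # assumed
fcfs = project_fcf(inputs)
ke = cost_of_equity(0.04, 1.2, 0.05)  # assumed CAPM inputs
print(f"{fcfs[0]:.1f} {ke:.1%}")  # 144.0 10.0%
```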

### For Sensitivity Analysis
- Base case model
- Variable ranges to test
- Key metrics to track

### For Monte Carlo Simulation
- Probability distributions for uncertain variables
- Correlation assumptions between variables
- Number of iterations (typically 1,000-10,000)
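
A correlation assumption can be imposed by mixing independent standard normal draws. This sketch uses the two-variable Cholesky form and assumes both inputs are normally distributed; the variable pair, parameters, correlation of 0.6, and helper names are hypothetical.

```python
import math
import random
import statistics


def correlated_draws(n, mean_a, sd_a, mean_b, sd_b, rho, seed=7):
    """Sample n pairs of normal variables with correlation rho (hypothetical helper)."""
    rng = random.Random(seed)
    a_vals, b_vals = [], []
    for _ in range(n):
        z1, z2 = rng.gauss(0, 1), rng.gauss(0, 1)
        # Mixing keeps unit variance while giving corr(z1, mixed) = rho.
        mixed = rho * z1 + math.sqrt(1 - rho ** 2) * z2
        a_vals.append(mean_a + sd_a * z1)
        b_vals.append(mean_b + sd_b * mixed)
    return a_vals, b_vals


def pearson(xs, ys):
    """Sample Pearson correlation, used to check the draws."""
    mx, my = statistics.fmean(xs), statistics.fmean(ys)
    cov = sum((x - mx) * (y - my) for x, y in zip(xs, ys))
    var_x = sum((x - mx) ** 2 for x in xs)
    var_y = sum((y - my) ** 2 for y in ys)
    return cov / math.sqrt(var_x * var_y)


# Assumed: revenue growth and operating margin tend to move together.
growth, margin = correlated_draws(10_000, 0.08, 0.02, 0.20, 0.03, rho=0.6)
print(f"sample correlation: {pearson(growth, margin):.2f}")
```

With more than two variables, the same idea applies using the Cholesky factor of the full correlation matrix.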

### For Scenario Planning
- Scenario definitions and assumptions
- Probability weights for scenarios
- Key performance indicators to track

## Output Formats

### DCF Model Output
- Complete financial projections
- Free cash flow calculations
- Terminal value computation
- Enterprise and equity value summary
- Implied valuation multiples
- Excel workbook with full model

### Sensitivity Analysis Output
- Sensitivity tables showing value ranges
- Tornado chart of key drivers
- Break-even analysis
- Charts relating each tested variable to the tracked metric
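
Break-even analysis asks which input value makes the model output equal a given target. One possible approach, sketched with bisection, solves for the WACC at which a stand-in perpetuity model equals an assumed price of 1,020; the model, search bounds, and `break_even` helper are hypothetical.

```python
def break_even(model, target, low, high, tol=1e-10):
    """Bisection for x in [low, high] where model(x) == target (hypothetical helper)."""
    gap_low = model(low) - target
    if gap_low * (model(high) - target) > 0:
        raise ValueError("target is not bracketed by the search range")
    while high - low > tol:
        mid = (low + high) / 2
        gap_mid = model(mid) - target
        if gap_low * gap_mid <= 0:  # sign change lies in the lower half
            high = mid
        else:
            low, gap_low = mid, gap_mid
    return (low + high) / 2


def value_at(wacc):
    # Assumed stand-in model: FCF of 100 growing at 2% in perpetuity.
    return 100.0 * 1.02 / (wacc - 0.02)


wacc_be = break_even(value_at, target=1_020.0, low=0.03, high=0.30)
print(f"{wacc_be:.2%}")  # 12.00%
```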

### Monte Carlo Output
- Probability distribution of valuations
- Confidence intervals (e.g., 90%, 95%)
- Statistical summary (mean, median, standard deviation)
- Risk metrics (value at risk (VaR), probability of loss)
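
These statistics can be read directly from the simulated valuations. The sketch assumes loss is measured against a purchase cost and defines 95% VaR as the loss at the 5th percentile of gains and losses; `risk_summary` is hypothetical, and an evenly spaced list stands in for real simulation output.

```python
import statistics


def risk_summary(values, cost, tail_pct=5):
    """Summarize gains/losses relative to cost (hypothetical helper)."""
    pnl = [v - cost for v in values]
    # 99 cut points; index k - 1 holds the k-th percentile.
    percentiles = statistics.quantiles(pnl, n=100, method="inclusive")
    return {
        "mean": statistics.mean(pnl),
        "median": statistics.median(pnl),
        "std_dev": statistics.stdev(pnl),
        "var": max(-percentiles[tail_pct - 1], 0.0),  # reported as a positive loss
        "p_loss": sum(x < 0 for x in pnl) / len(pnl),
    }


values = list(range(900, 1101, 2))  # placeholder for simulated valuations
summary = risk_summary(values, cost=950)  # assumed purchase cost
print(summary["var"])  # 40.0
```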

### Scenario Planning Output
- Scenario comparison table
- Probability-weighted expected values
- Decision tree visualization
- Risk-return profiles
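
The values behind a decision tree are typically computed by rolling back from the leaves. This sketch assumes a risk-neutral decision maker who picks the branch with the highest expected value; the tuple layout, branches, and payoffs are invented for illustration.

```python
def rollback(node):
    """Expected value of a tree node; node layout is a hypothetical (kind, data) tuple."""
    kind, data = node
    if kind == "payoff":
        return data
    if kind == "chance":  # data: list of (probability, child)
        return sum(p * rollback(child) for p, child in data)
    if kind == "decision":  # data: {option name: child}; take the best option
        return max(rollback(child) for child in data.values())
    raise ValueError(f"unknown node kind: {kind}")


# Assumed options and payoffs.
options = {
    "expand": ("chance", [(0.6, ("payoff", 300.0)), (0.4, ("payoff", -150.0))]),
    "hold": ("payoff", 80.0),
}
best_option = max(options, key=lambda name: rollback(options[name]))
tree_value = rollback(("decision", options))
print(best_option, round(tree_value))  # expand 120
```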

## Model Types Supported

1. **Corporate Valuation**
   - Mature companies with stable cash flows
   - Growth companies with J-curve projections
   - Turnaround situations

2. **Project Finance**
   - Infrastructure projects
   - Real estate developments
   - Energy projects

3. **M&A Analysis**
   - Acquisition valuations
   - Synergy modeling
   - Accretion/dilution analysis

4. **LBO Models**
   - Leveraged buyout analysis
   - Returns analysis: internal rate of return (IRR) and multiple on invested capital (MOIC)
   - Debt capacity assessment
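
The headline metrics for the M&A and LBO model types can be sketched as follows. The IRR solver uses bisection and assumes annual cash flows with a single sign change; the deal figures and function names are hypothetical.

```python
# All function names and deal figures below are hypothetical.

def irr(cash_flows, low=-0.99, high=10.0):
    """Bisection on NPV, assuming an outflow at t=0 followed by inflows."""
    for _ in range(200):
        mid = (low + high) / 2
        npv = sum(cf / (1 + mid) ** t for t, cf in enumerate(cash_flows))
        if npv > 0:  # rate is too low; NPV falls as the rate rises
            low = mid
        else:
            high = mid
    return (low + high) / 2


def moic(cash_flows):
    """Total proceeds divided by total invested capital, ignoring timing."""
    invested = -sum(cf for cf in cash_flows if cf < 0)
    return sum(cf for cf in cash_flows if cf > 0) / invested


def eps_accretion(acq_income, acq_shares, tgt_income, synergies, financing_cost, new_shares):
    """Change in EPS versus standalone; synergies and financing cost are after tax."""
    standalone = acq_income / acq_shares
    combined_income = acq_income + tgt_income + synergies - financing_cost
    return combined_income / (acq_shares + new_shares) / standalone - 1


# LBO: invest 400; exit in year 5 at EV 1,500 less 500 of net debt.
flows = [-400.0, 0.0, 0.0, 0.0, 0.0, 1_500.0 - 500.0]
print(f"MOIC {moic(flows):.1f}x, IRR {irr(flows):.1%}")  # MOIC 2.5x, IRR 20.1%
accretion = eps_accretion(500.0, 100.0, 100.0, 20.0, 10.0, 20.0)
print(f"EPS change {accretion:+.1%}")  # EPS change +1.7%
```

A positive EPS change indicates an accretive deal and a negative one a dilutive deal.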

## Best Practices Applied

### Modeling Standards
- Consistent formatting and structure
- Clear assumption documentation
- Separation of inputs, calculations, and outputs
- Error checking and validation
- Version control and change tracking

### Valuation Principles
- Use multiple valuation methods for triangulation
- Apply appropriate risk adjustments
- Consider market comparables
- Validate against trading multiples
- Document key assumptions clearly
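
One common form of triangulation is to translate each terminal value method into the terms of the other. The sketch below, with assumed figures and hypothetical helper names, derives the EBITDA multiple implied by a growth rate and the growth rate implied by a peer multiple.

```python
# Hypothetical helpers; all inputs refer to the final forecast year.

def implied_multiple(fcf, ebitda, wacc, growth):
    """EV/EBITDA multiple implied by a perpetuity growth terminal value."""
    return fcf * (1 + growth) / (wacc - growth) / ebitda


def implied_growth(fcf, ebitda, wacc, multiple):
    """Solve TV = fcf * (1 + g) / (wacc - g) for g, where TV = ebitda * multiple."""
    tv = ebitda * multiple
    return (tv * wacc - fcf) / (tv + fcf)


fcf, ebitda, wacc = 100.0, 150.0, 0.10  # assumed inputs
multiple = implied_multiple(fcf, ebitda, wacc, growth=0.02)
growth = implied_growth(fcf, ebitda, wacc, multiple=10.0)  # assumed peer multiple
print(f"{multiple:.1f}x {growth:.1%}")  # 8.5x 3.1%
```

An implied multiple far from trading comparables, or an implied growth rate above plausible long-run economic growth, suggests the terminal assumption needs another look.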

### Risk Management
- Identify and quantify key risks
- Use probability-weighted scenarios
- Stress-test extreme cases
- Consider correlation effects
- Provide confidence intervals

## Example Usage

"Build a DCF model for this technology company using the attached financials"

"Run a Monte Carlo simulation on this acquisition model with 5,000 iterations"

"Create a sensitivity analysis showing the impact of growth rate and WACC on valuation"

"Develop three scenarios for this expansion project with probability weights"

## Scripts Included

- `dcf_model.py`: Complete DCF valuation engine
- `sensitivity_analysis.py`: Sensitivity testing framework

## Limitations and Disclaimers

- Models are only as good as their assumptions
- Past performance doesn't guarantee future results
- Market conditions can change rapidly
- Regulatory and tax changes may impact results
- Interpreting results requires professional judgment
- Model output is not a substitute for professional financial advice

## Quality Checks

The model automatically performs:
1. Balance sheet balancing checks
2. Cash flow reconciliation
3. Circular reference resolution
4. Sensitivity bound checking
5. Statistical validation of Monte Carlo results
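
The first three checks might look like this minimal sketch, which is not drawn from the included scripts. It assumes the circularity comes from interest charged on the average debt balance, ignores taxes, and resolves the loop by fixed-point iteration; names, tolerances, and figures are hypothetical.

```python
import math

# Hypothetical helpers and tolerances.

def balance_sheet_balances(assets, liabilities, equity, tol=1e-6):
    """Assets must equal liabilities plus equity."""
    return math.isclose(assets, liabilities + equity, abs_tol=tol)


def cash_reconciles(opening, operating, investing, financing, closing, tol=1e-6):
    """Opening cash plus net cash flow must equal closing cash."""
    return math.isclose(opening + operating + investing + financing, closing, abs_tol=tol)


def solve_interest(opening_debt, cash_before_interest, rate, tol=1e-9, max_iter=100):
    """Interest depends on closing debt, which in turn depends on interest."""
    interest = rate * opening_debt  # initial guess
    for _ in range(max_iter):
        # All cash left after interest is assumed to repay debt.
        closing_debt = opening_debt - (cash_before_interest - interest)
        updated = rate * (opening_debt + closing_debt) / 2
        if abs(updated - interest) < tol:
            return updated, closing_debt
        interest = updated
    raise RuntimeError("circular reference did not converge")


interest, closing_debt = solve_interest(1_000.0, 200.0, 0.08)  # assumed figures
print(round(interest, 2), round(closing_debt, 2))  # 75.0 875.0
```

Capping the iteration count makes a non-converging loop fail loudly instead of returning a stale value.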

## Updates and Maintenance

- Models follow current financial theory and practice
- Default market parameters are updated regularly
- Regulatory changes are incorporated into the models
- Models are refined continuously based on usage patterns
